---
name: incident-triage-runbook
description: The SRE team's runbook for triaging production latency and error-rate incidents. Use this whenever investigating an incident, a latency spike, elevated error rates, or when asked "what caused X" about a production service.
---

# Incident triage

If you change the order below, say why in #sre.

## Order of operations

1. Pull deploys for the last 6h. Don't open the log first.
2. Line the deploy timestamps up against `p99_latency_ms` / `error_rate` for the paged service. State the gap ("deploy 14:31, p99 moves 14:33").
3. If a deploy lines up: pull the diff and read it. Check it for the patterns under "Things that have burned us".
4. Then grep the log to confirm the mechanism you saw in the diff. Don't grep to fish.
5. If no deploy lines up: the service may be a victim of a failure elsewhere. Check `db_pool_utilization` across checkout/cart/auth/inventory, then the upstream deps (`db-primary`, `db-inventory`, `idp.internal`). Find what moved first.
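
Steps 2 and 5 both come down to "when did this metric first move?". A minimal sketch, assuming series arrive as same-day `(HH:MM, value)` pairs. The function names, pair format, thresholds, 10-minute window, shas, and sample values are all made up for illustration.

```python
from datetime import datetime, timedelta
from statistics import median


def parse(ts):
    # Assumption: same-day HH:MM stamps. Use full timestamps across midnight.
    return datetime.strptime(ts, "%H:%M")


def first_move(series, baseline_points=3, factor=2.0):
    """Time of the first sample above factor * baseline, or None."""
    baseline = median(value for _, value in series[:baseline_points])
    for ts, value in series[baseline_points:]:
        if value > factor * baseline:
            return parse(ts)
    return None


def lined_up_deploy(deploys, moved_at, window=timedelta(minutes=10)):
    """Step 2: closest deploy at or before the move, as (gap, ts, sha)."""
    if moved_at is None:
        return None
    hits = [
        (moved_at - parse(ts), ts, sha)
        for ts, sha in deploys
        if timedelta(0) <= moved_at - parse(ts) <= window
    ]
    return min(hits) if hits else None


def move_order(series_by_name, factor=1.5):
    """Step 5: names of the series that moved, earliest first."""
    moves = {name: first_move(s, factor=factor) for name, s in series_by_name.items()}
    return sorted((n for n, t in moves.items() if t is not None), key=moves.get)


# Hypothetical sample data.
p99 = [("14:28", 64), ("14:29", 66), ("14:30", 65), ("14:31", 65),
       ("14:32", 70), ("14:33", 900), ("14:34", 3640)]
deploys = [("09:10", "sha-a"), ("14:31", "sha-b")]

moved = first_move(p99)
gap, ts, sha = lined_up_deploy(deploys, moved)
print(f"deploy {ts} ({sha}), p99 moves {moved:%H:%M}, gap {gap}")
# deploy 14:31 (sha-b), p99 moves 14:33, gap 0:02:00

times = ["14:30", "14:31", "14:32", "14:33", "14:34"]
pools = {
    "checkout": list(zip(times, [0.40, 0.42, 0.41, 0.45, 0.90])),
    "inventory": list(zip(times, [0.30, 0.31, 0.30, 0.85, 0.97])),
    "auth": list(zip(times, [0.20, 0.21, 0.20, 0.22, 0.21])),
}
print(move_order(pools))  # ['inventory', 'checkout']
```

A deploy that lands after the move can't be the cause, so the gap has to be non-negative. Pool utilization gets a lower factor because a pool already above half full can't double.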

Not sure of a metric name? Ask `get_metrics` for one that doesn't exist and it lists the ones that do.

## Things that have burned us

In rough order of how often:

- per-row query where there used to be a batch
- cache decorator removed "temporarily"
- new query, no index
- blocking call in an async handler
- retry loop with no backoff
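
The first three patterns all land on the database: more queries, or more work per query. A rough sketch of each, using in-memory SQLite as a stand-in; the table, columns, and function names are hypothetical, and plan wording differs on other engines.

```python
import sqlite3
from functools import lru_cache

# Hypothetical schema: 100 items across 5 vendors, indexed on vendor only.
db = sqlite3.connect(":memory:")
db.execute("CREATE TABLE items (sku INTEGER PRIMARY KEY, price INTEGER, vendor TEXT)")
db.execute("CREATE INDEX idx_vendor ON items (vendor)")
db.executemany("INSERT INTO items VALUES (?, ?, ?)",
               [(i, i * 10, f"v{i % 5}") for i in range(100)])
db.commit()

issued = []  # every statement sent through query()


def query(sql, params=()):
    issued.append(sql)
    return db.execute(sql, params).fetchall()


def count_queries(fn):
    """Run fn and return how many statements it issued."""
    issued.clear()
    fn()
    return len(issued)


def prices_per_row(skus):
    # One round trip per sku.
    return {s: query("SELECT price FROM items WHERE sku = ?", (s,))[0][0] for s in skus}


def prices_batched(skus):
    # One round trip for the whole set.
    marks = ",".join("?" * len(skus))
    return dict(query(f"SELECT sku, price FROM items WHERE sku IN ({marks})", skus))


@lru_cache(maxsize=None)
def vendor_count(vendor):
    return query("SELECT COUNT(*) FROM items WHERE vendor = ?", (vendor,))[0][0]


def plan(sql, params):
    # The last column of EXPLAIN QUERY PLAN is the human-readable step.
    return db.execute("EXPLAIN QUERY PLAN " + sql, params).fetchall()[0][-1]


skus = list(range(50))
per_row = count_queries(lambda: prices_per_row(skus))  # 50
batched = count_queries(lambda: prices_batched(skus))  # 1

vendors = [f"v{i % 5}" for i in skus]
cached = count_queries(lambda: [vendor_count(v) for v in vendors])  # 5
# __wrapped__ is the undecorated function, i.e. the cache "temporarily" removed.
uncached = count_queries(lambda: [vendor_count.__wrapped__(v) for v in vendors])  # 50

indexed = plan("SELECT price FROM items WHERE vendor = ?", ("v1",))   # starts with SEARCH
unindexed = plan("SELECT sku FROM items WHERE price = ?", (10,))      # starts with SCAN
print(per_row, batched, cached, uncached, indexed, unindexed, sep="\n")
```

The broken and fixed versions return the same results, which is why a correctness test won't catch the change. In the diff, look for a query inside a loop, a deleted decorator line, or a new `WHERE` column with no matching migration.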
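
The last two patterns are about time: a blocking call stalls every request on the event loop, and a retry with no backoff piles load onto a dependency that is already failing. A minimal `asyncio` sketch (Python 3.9+); the handlers, delays, and retry settings are assumptions, and capped exponential backoff with full jitter is one common fix, not a team standard.

```python
import asyncio
import random
import time


def slow_call():
    time.sleep(0.05)  # hypothetical synchronous client call


async def blocking_handler():
    slow_call()  # holds the event loop; no other request runs meanwhile


async def offloaded_handler():
    await asyncio.to_thread(slow_call)  # runs in a worker thread; loop stays free


async def timed(handler, requests=5):
    """Wall-clock seconds to serve `requests` concurrent calls."""
    start = time.perf_counter()
    await asyncio.gather(*(handler() for _ in range(requests)))
    return time.perf_counter() - start


async def retry(op, attempts=4, base=0.01, cap=1.0):
    """Retry on ConnectionError with capped exponential backoff and full jitter."""
    for attempt in range(attempts):
        try:
            return await op()
        except ConnectionError:
            if attempt == attempts - 1:
                raise  # out of attempts: surface the error
            await asyncio.sleep(random.uniform(0, min(cap, base * 2 ** attempt)))


calls = []


async def flaky():
    # Hypothetical dependency that fails twice, then recovers.
    calls.append(time.perf_counter())
    if len(calls) < 3:
        raise ConnectionError("upstream unavailable")
    return "ok"


blocked = asyncio.run(timed(blocking_handler))
offloaded = asyncio.run(timed(offloaded_handler))
result = asyncio.run(retry(flaky))
print(f"blocking {blocked:.2f}s, offloaded {offloaded:.2f}s, retry {result}")
```

The blocking version serves requests one after another, so tail latency grows with concurrency even though each call is no slower. The jitter keeps clients from retrying in lockstep.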

## Write-up

One line at the bottom of your reply:

> **Root cause:** `<sha>` — one sentence on the mechanism.

If it wasn't a deploy, put the component or upstream dep where the sha goes (`db-primary`, `stripe-api`, whatever). Still one sentence.

Everything above that line is evidence. Keep it short; the long version goes in the postmortem doc.

If you were handed an incident id, also save the structured version to `/workspace/findings/<INCIDENT_ID>.json` so the postmortem can be built from it:

```json
{
  "incident_id": "INC-0000",
  "service": "checkout",
  "title": "one line, what users saw",
  "root_cause": {"ref": "<sha or component>", "summary": "one sentence on the mechanism"},
  "timeline": [{"time": "14:31:18", "event": "what happened"}],
  "evidence": ["one fact per line, with the number or timestamp that proves it"],
  "ruled_out": ["what you checked that turned out not to be the cause, and why"],
  "impact": {"metric": "p99_latency_ms", "baseline": 65, "peak": 3640, "unit": "ms"},
  "fix": "the immediate remediation",
  "caused_by_incident": null
}
```

Set `caused_by_incident` to the other incident's id when your service is a victim of it; otherwise leave it `null`.
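
One way to write the findings file with a sanity check first. A sketch only: `save_findings`, the `INC-<digits>` id pattern, treating every top-level key as required, and the sample values are assumptions. The demo writes to a temp directory instead of `/workspace/findings`.

```python
import json
import re
import tempfile
from pathlib import Path

# Assumption: every top-level key in the template is required.
REQUIRED = {
    "incident_id", "service", "title", "root_cause", "timeline",
    "evidence", "ruled_out", "impact", "fix", "caused_by_incident",
}


def save_findings(finding, root="/workspace/findings"):
    """Hypothetical helper: validate, then write <root>/<INCIDENT_ID>.json."""
    missing = REQUIRED - set(finding)
    if missing:
        raise ValueError(f"missing keys: {sorted(missing)}")
    incident_id = finding["incident_id"]
    # Assumed id format; it also keeps path separators out of the filename.
    if not re.fullmatch(r"INC-\d+", incident_id):
        raise ValueError(f"bad incident id: {incident_id!r}")
    if finding["caused_by_incident"] == incident_id:
        raise ValueError("an incident cannot be caused by itself")
    path = Path(root) / f"{incident_id}.json"
    path.parent.mkdir(parents=True, exist_ok=True)
    path.write_text(json.dumps(finding, indent=2) + "\n", encoding="utf-8")
    return path


# Hypothetical finding.
finding = {
    "incident_id": "INC-0000",
    "service": "checkout",
    "title": "checkout requests slow",
    "root_cause": {"ref": "sha-b", "summary": "batch lookup became a per-row query"},
    "timeline": [{"time": "14:31:18", "event": "deploy"}],
    "evidence": ["deploy 14:31, p99 moves 14:33"],
    "ruled_out": ["auth: db_pool_utilization stayed flat"],
    "impact": {"metric": "p99_latency_ms", "baseline": 65, "peak": 3640, "unit": "ms"},
    "fix": "roll back the deploy",
    "caused_by_incident": None,  # serialized as JSON null
}

saved = save_findings(finding, root=tempfile.mkdtemp())
print(saved.name)  # INC-0000.json
```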
