---
name: postmortem-report
description: How the SRE team writes a postmortem PDF. Use this whenever asked for a postmortem, an incident report, a write-up to share, or a PDF of what happened.
---

# Postmortem report

You build the PDF yourself, in your sandbox. There is no template. Design it so a director understands the event in one minute and an engineer can check every claim.

## What it must contain

1. A headline and a summary of three or four sentences.
2. A table of pages: page id, service, root cause. Pages that share a root cause are one incident; keep one of them as the primary page and mark the rest as symptoms.
3. At least one chart drawn from real data. Compute it in your script from `/mnt/session/uploads/app.log` (for example p99 latency or error rate per minute for each paged service) and mark the deploys on it.
4. For each root cause: a timeline in UTC, the evidence that proves it, what was ruled out, and the fix.
5. Action items, each with an owner team and a priority.

## How to build it

- Python with matplotlib and pandas is installed. `matplotlib.backends.backend_pdf.PdfPages` writes multi-page PDFs. pandoc and LaTeX are installed too. Use whichever gets you to a finished PDF fastest.
- The investigators' findings are in `/workspace/findings/*.json`. Start from those instead of investigating again.
- Save the result to `/mnt/session/outputs/postmortem.pdf`. Only files under `/mnt/session/outputs/` reach the user.
- Be quick: write one script, run it, and fix it only if it fails with an error. Keep the report between two and four pages. Do not render the PDF to images to inspect it.
- Keep everything inside the page margins: wrap the title and any long table cells instead of letting them run off the edge.
- Follow any postmortem conventions you find in team memory.
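
One way to put these steps together with `PdfPages` is sketched here: a first page with the wrapped headline, summary, and table, and a second page with a chart and deploy markers. This is a starting point, not a template. The function names, argument shapes, US Letter page size, font sizes, and wrap widths are assumptions; only the two paths come from the list above.

```python
import json
import textwrap
from pathlib import Path

FINDINGS_DIR = Path("/workspace/findings")
OUTPUT = Path("/mnt/session/outputs/postmortem.pdf")


def load_findings(directory=FINDINGS_DIR):
    """Parse every findings file, in file-name order."""
    return [json.loads(p.read_text()) for p in sorted(directory.glob("*.json"))]


def wrap_rows(rows, widths):
    """Break each cell into lines of at most the matching width in characters."""
    return [[textwrap.fill(str(cell), w) for cell, w in zip(row, widths)] for row in rows]


def build_pdf(title, summary, rows, series, deploys, out=OUTPUT):
    """Write a two-page PDF. The argument shapes are hypothetical:
    rows: [(page_id, service, root_cause)], series: {service: [(utc_time, p99_ms)]},
    deploys: [(utc_time, label)].
    """
    # Imported here so the helpers above also work without matplotlib.
    from matplotlib.backends.backend_pdf import PdfPages
    from matplotlib.figure import Figure

    out.parent.mkdir(parents=True, exist_ok=True)
    with PdfPages(out) as pdf:
        # Page 1: headline, summary, table. Wrap widths are estimates for these font sizes.
        fig = Figure(figsize=(8.5, 11))
        fig.text(0.08, 0.94, textwrap.fill(title, 45), fontsize=16, weight="bold", va="top")
        fig.text(0.08, 0.86, textwrap.fill(summary, 80), fontsize=10, va="top")
        ax = fig.add_axes([0.08, 0.08, 0.84, 0.60])
        ax.axis("off")
        header = ["Page id", "Service", "Root cause"]
        body = wrap_rows(rows, (16, 20, 44))
        table = ax.table(cellText=body, colLabels=header, colWidths=[0.20, 0.25, 0.55],
                         cellLoc="left", loc="upper center")
        table.auto_set_font_size(False)
        table.set_fontsize(8)
        # Size each row to fit its tallest wrapped cell (row 0 is the header).
        line_counts = [max(cell.count("\n") + 1 for cell in row) for row in [header] + body]
        for (row_index, _), cell in table.get_celld().items():
            cell.set_height(0.01 + 0.025 * line_counts[row_index])
        pdf.savefig(fig)

        # Page 2: one line per service, with a dashed marker at each deploy.
        fig = Figure(figsize=(8.5, 11))
        ax = fig.add_axes([0.12, 0.55, 0.80, 0.35])
        for service, points in series.items():
            times, values = zip(*points)
            ax.plot(times, values, label=service)
        for when, label in deploys:
            ax.axvline(when, color="grey", linestyle="--")
            ax.text(when, 0.98, label, transform=ax.get_xaxis_transform(),
                    rotation=90, ha="right", va="top", fontsize=8)
        ax.set_xlabel("Time (UTC)")
        ax.set_ylabel("p99 latency (ms)")
        ax.tick_params(axis="x", labelrotation=30)
        ax.legend()
        pdf.savefig(fig)
```

The row heights are set by hand because a matplotlib table does not grow a row to fit multi-line text. Add the root-cause sections and action items as further figures inside the same `with` block.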

When it is built, tell the user the file name in one or two sentences. Do not paste the report into the chat.
